# Developability checks: what to compute and how (open tools only)

Everything here runs on CPU in seconds per design with python + biopython + freesasa (or biotite/prody) + DSSP, given the sequence and the designed (or re-predicted) complex model. Report values; compare to reference proteins or controls; do not invent pass/fail cut-offs. The sequence-only items below (motif counts and positions, pI and net charge, hydrophobic and charged windows, candidate protease sites, A280, cysteines) come out of `scripts/sequence_profile.py` as one table; exposure, interface membership and everything structure-based are computed as described here.

## 1. Chemical liabilities (sequence regex, then keep the exposed ones)
| Liability | Motif / rule | Notes |
|---|---|---|
| Asn deamidation | N-G (highest), N-S, N-T, N-N, N-H | rank NG ≫ NS > NT/NN; flexible, exposed loops deamidate fastest |
| Asp isomerisation | D-G (highest), D-S, D-T, D-D | iso-Asp formation; same exposure logic (the bundled script counts the two commonest, D-G and D-S) |
| Acid-labile bond | D-P | cleavage at low pH |
| Oxidation | M, W (also exposed H, C) with side-chain relative SASA > ~20 % | buried Met is low risk |
| N-glycosylation sequon | N-X-[S/T], X ≠ P | only matters if ever expressed in eukaryotic hosts; still report |
| Free cysteine | odd Cys count / unpaired Cys in the model | scrambling, dimerisation |
| N-terminal Gln / Glu | Q or E at position 1 | pyro-Glu formation |
| N-terminal Met processing | Met retained unless residue 2 is small (G, A, S, C, T, P, V) | affects the actual N-terminus of an E. coli product |
| Lys/Arg clusters, poly-ion runs, low complexity | ≥ 4 consecutive identical or same-charge residues; SEG-style low complexity | expression and non-specific binding flags |

For every hit, record: position, relative SASA of the residue(s) (freesasa on the monomer model), secondary structure (DSSP), and whether it lies in the designed interface (any heavy atom within 4–5 Å of the target in the complex model). An NG buried in a helix core and an NG in an exposed interface loop carry different risks; say which one you have.
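
A minimal sketch of the motif scan and per-hit record, assuming per-residue relative SASA (0–1) and a DSSP string have already been computed in sequence order. The function names, input layout and 4.5 Å default are illustrative assumptions, not the interface of `scripts/sequence_profile.py`; Cys pairing and SEG-style low complexity are left out.

```python
import math
import re

# Lookaheads consume only the first residue, so overlapping motifs
# (e.g. N-N and N-G in "NNG") are both reported.
MOTIFS = {
    "deamidation": r"N(?=[GSTNH])",
    "isomerisation": r"D(?=[GSTD])",
    "acid_labile": r"D(?=P)",
    "oxidation": r"[MWHC]",  # only meaningful once filtered by exposure
    "sequon": r"N(?=[^P][ST])",
    "pyro_glu": r"^[QE]",
    "identical_run": r"(.)\1{3,}",
    "same_charge_run": r"[KR]{4,}|[DE]{4,}",
}


def scan_liabilities(seq):
    """Hypothetical helper: (liability, 1-based start) for every motif hit."""
    return [(name, m.start() + 1)
            for name, pattern in MOTIFS.items()
            for m in re.finditer(pattern, seq)]


def met_retained(seq):
    """True if an initiator Met is expected to stay on an E. coli product."""
    return len(seq) > 1 and seq[0] == "M" and seq[1] not in "GASCTPV"


def interface_residues(binder_atoms, target_xyz, cutoff=4.5):
    """binder_atoms: (position, xyz) heavy atoms. Assumed cutoff: 4.5 A."""
    return {pos for pos, xyz in binder_atoms
            if any(math.dist(xyz, t) <= cutoff for t in target_xyz)}


def annotate(hits, rel_sasa, dssp, interface):
    """Attach exposure, secondary structure and interface membership to hits."""
    return [{"liability": name, "position": pos,
             "rel_sasa": rel_sasa[pos - 1], "ss": dssp[pos - 1],
             "interface": pos in interface}
            for name, pos in hits]
```

The sketch annotates every hit instead of discarding buried ones, so the exposure filter stays visible in the report.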

## 2. Charge
- pI and net charge at pH 7.4: Biopython ProtParam (or Henderson–Hasselbalch with standard pKa values). Report the His count overall and at the interface: His titrates near neutral pH, so binding may change in acidic compartments (tumour microenvironment, endosomes).
- Charge patches: assign +1 (K, R; H +0.1) / −1 (D, E) to exposed side chains (relative SASA > 25 %), cluster exposed charged atoms by distance (e.g. single-linkage at 6–8 Å), report the largest positive and largest negative patch as residue count and solvent-exposed area (Å²).
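
A minimal sketch of both charge checks, using Henderson–Hasselbalch with bisection for the pI and single-linkage clustering for patches. The pKa set, the `Atom` record, the 7 Å default, clustering each sign separately and ranking patches by area are all assumptions; ProtParam uses its own pKa values, so expect small differences.

```python
import math
from collections import namedtuple

# Assumed pKa set; use the same one for designs and reference proteins.
N_TERM, C_TERM = 8.6, 3.6
POS_PKA = {"K": 10.8, "R": 12.5, "H": 6.5}
NEG_PKA = {"D": 3.9, "E": 4.1, "C": 8.5, "Y": 10.1}
CHARGE = {"K": 1.0, "R": 1.0, "H": 0.1, "D": -1.0, "E": -1.0}

# Hypothetical record for one charged side-chain atom (sasa in A^2).
Atom = namedtuple("Atom", "pos aa xyz sasa")


def net_charge(seq, ph=7.4):
    pos = [N_TERM] + [POS_PKA[a] for a in seq if a in POS_PKA]
    neg = [C_TERM] + [NEG_PKA[a] for a in seq if a in NEG_PKA]
    return (sum(1 / (1 + 10 ** (ph - pk)) for pk in pos)
            - sum(1 / (1 + 10 ** (pk - ph)) for pk in neg))


def isoelectric_point(seq, tol=1e-3):
    """Bisection works because net charge falls monotonically with pH."""
    lo, hi = 0.0, 14.0
    while hi - lo > tol:
        mid = (lo + hi) / 2
        if net_charge(seq, mid) > 0:
            lo = mid
        else:
            hi = mid
    return (lo + hi) / 2


def single_linkage(atoms, cutoff):
    """Connected components of the 'within cutoff' distance graph."""
    remaining, clusters = set(range(len(atoms))), []
    while remaining:
        stack, cluster = [remaining.pop()], []
        while stack:
            i = stack.pop()
            cluster.append(atoms[i])
            near = {j for j in remaining
                    if math.dist(atoms[i].xyz, atoms[j].xyz) <= cutoff}
            remaining -= near
            stack.extend(near)
        clusters.append(cluster)
    return clusters


def largest_patch(atoms, rel_sasa, sign, cutoff=7.0):
    """(residue count, area) of the largest patch; sign is +1 or -1."""
    exposed = [a for a in atoms
               if CHARGE.get(a.aa, 0.0) * sign > 0 and rel_sasa[a.pos - 1] > 0.25]
    patches = [(len({a.pos for a in c}), sum(a.sasa for a in c))
               for c in single_linkage(exposed, cutoff)]
    return max(patches, key=lambda p: p[1], default=(0, 0.0))
```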

## 3. Hydrophobic surface, split by face
- Per-atom SASA with freesasa on the binder ALONE (from the complex model with the target deleted). Hydrophobic patch = connected set of exposed side-chain atoms of A, V, I, L, M, F, W, Y, P (C if present) within ~5 Å; report the largest patch area and total exposed hydrophobic area.
- SAP-like score per residue: sum over atoms within a 5 Å (or 10 Å) sphere of (atom SASA / max side-chain SASA of that residue type) × residue hydrophobicity (Black & Mould scale, Gly = 0 reference) — after Chennamsetty et al. 2009. Report the maximum per-residue SAP and list residues with SAP > 0 (a net-hydrophobic exposed neighbourhood, Chennamsetty's colouring convention) on the free surface; compare the count to the same number for your positive control / reference proteins rather than to a fixed cut-off.
- Run both calculations separately for the interface residues (within 4–5 Å of the target in the complex) and for the non-interface surface. The interface is allowed to be hydrophobic; a large hydrophobic patch on the free surface is the aggregation/non-specificity flag. Also report the interface hydrophobic fraction (for context, BindCraft keeps binder surface hydrophobicity < 35 %; that filter refers to the binder surface, not the interface alone).
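
One way the patch, SAP-like score and face split could fit together, as a sketch on a single static model. It assumes per-atom SASA from the binder alone; the `Atom` record and function names are hypothetical, and the hydrophobicity scale and maximum side-chain SASA table are passed in rather than hard-coded.

```python
import math
from collections import defaultdict, namedtuple
from statistics import fmean

# Hypothetical atom record; sasa (A^2) comes from the binder-only model.
Atom = namedtuple("Atom", "pos aa xyz sasa side_chain")
HYDROPHOBIC = set("AVILMFWYPC")


def patch_areas(atoms, cutoff=5.0):
    """Areas of connected exposed hydrophobic side-chain atoms, largest first."""
    pool = [a for a in atoms
            if a.side_chain and a.aa in HYDROPHOBIC and a.sasa > 0]
    remaining, areas = set(range(len(pool))), []
    while remaining:
        stack, area = [remaining.pop()], 0.0
        while stack:
            i = stack.pop()
            area += pool[i].sasa
            near = {j for j in remaining
                    if math.dist(pool[i].xyz, pool[j].xyz) <= cutoff}
            remaining -= near
            stack.extend(near)
        areas.append(area)
    return sorted(areas, reverse=True)


def sap_per_residue(atoms, max_sc_sasa, scale, radius=5.0):
    """Per-atom SAP-like sums, averaged over each residue's atoms."""
    gly = scale["G"]  # shift the scale so that Gly = 0
    side = [a for a in atoms if a.side_chain and a.aa != "G"]
    per_atom = defaultdict(list)
    for centre in atoms:
        per_atom[centre.pos].append(sum(
            a.sasa / max_sc_sasa[a.aa] * (scale[a.aa] - gly)
            for a in side if math.dist(a.xyz, centre.xyz) <= radius))
    return {pos: fmean(scores) for pos, scores in per_atom.items()}


def report_by_face(atoms, interface, max_sc_sasa, scale):
    """Summarise interface residues and the free surface separately."""
    sap = sap_per_residue(atoms, max_sc_sasa, scale)
    report = {}
    for face, inside in (("interface", True), ("free", False)):
        areas = patch_areas([a for a in atoms if (a.pos in interface) == inside])
        face_sap = {p: s for p, s in sap.items() if (p in interface) == inside}
        report[face] = {
            "largest_patch": areas[0] if areas else 0.0,
            "total_area": sum(areas),
            "max_sap": max(face_sap.values(), default=0.0),
            "sap_positive": sorted(p for p, s in face_sap.items() if s > 0),
        }
    return report
```

SAP is computed once on the whole binder and split afterwards, so residues at the rim of the interface still see their real neighbours.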

## 4. Aggregation-prone stretches (heuristic if no dedicated predictor is installed)
- Compute sliding-window mean hydrophobicity (Kyte–Doolittle, window 5–7) and β-propensity; flag windows that score high on both and are not buried in the model. If Aggrescan3D, CamSol, TANGO/WALTZ or NetSolP are installed and licensed where required, run them and say which; otherwise say "heuristic only". TANGO, CamSol and NetMHCIIpan carry academic/commercial restrictions; Aggrescan3D standalone and NetSolP are openly distributed.
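
A minimal sketch of the heuristic. As a simplification it swaps a numeric β-propensity scale for the fraction of residues in an assumed set of β-favouring amino acids. The function names are hypothetical, and the thresholds have no defaults so that they come from your reference proteins.

```python
from statistics import fmean

KYTE_DOOLITTLE = {
    "A": 1.8, "R": -4.5, "N": -3.5, "D": -3.5, "C": 2.5,
    "Q": -3.5, "E": -3.5, "G": -0.4, "H": -3.2, "I": 4.5,
    "L": 3.8, "K": -3.9, "M": 1.9, "F": 2.8, "P": -1.6,
    "S": -0.8, "T": -0.7, "W": -0.9, "Y": -1.3, "V": 4.2,
}
BETA_FAVOURING = set("VIYFWLTC")  # assumption: stand-in for a propensity scale


def window_profile(seq, rel_sasa, width=5):
    """Mean hydrophobicity, beta fraction and mean exposure per window."""
    rows = []
    for i in range(len(seq) - width + 1):
        window = seq[i:i + width]
        rows.append({
            "start": i + 1,
            "window": window,
            "kd": fmean(KYTE_DOOLITTLE[a] for a in window),
            "beta": sum(a in BETA_FAVOURING for a in window) / width,
            "rel_sasa": fmean(rel_sasa[i:i + width]),
        })
    return rows


def flag_windows(rows, kd_min, beta_min, sasa_min):
    """Keep windows that are hydrophobic, beta-rich and not buried."""
    return [r for r in rows
            if r["kd"] >= kd_min and r["beta"] >= beta_min
            and r["rel_sasa"] >= sasa_min]
```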

## 5. Protease exposure
Count the canonical sites that fall in DSSP loop/coil with relative SASA > 30 %: trypsin (after K/R, not before P), chymotrypsin (after F/W/Y/L), Asp-N (before D) and Glu-C (after E). Hyperstable helical bundles resist proteolysis in practice; this is a flag list for the lab's protease/serum assay, not a prediction.
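
A minimal sketch of the site count. It assumes "loop/coil" means any DSSP code other than helix (H, G, I) or strand (E, B), and it tests exposure only at the recognised residue; the function name is hypothetical.

```python
import re

# Each pattern matches the recognised residue and requires a peptide bond
# on the cleaved side, so chain termini are not counted as sites.
SITES = {
    "trypsin": r"[KR](?=[^P])",
    "chymotrypsin": r"[FWYL](?=.)",
    "asp_n": r"(?<=.)D",
    "glu_c": r"E(?=.)",
}
STRUCTURED = set("HGIEB")  # assumption: every other DSSP code is loop/coil


def exposed_protease_sites(seq, dssp, rel_sasa, min_sasa=0.30):
    """1-based positions of exposed loop sites, keyed by protease."""
    return {
        enzyme: [m.start() + 1 for m in re.finditer(pattern, seq)
                 if dssp[m.start()] not in STRUCTURED
                 and rel_sasa[m.start()] > min_sasa]
        for enzyme, pattern in SITES.items()
    }
```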

## 6. Stability and designability proxies
- Monomer re-prediction pLDDT and RMSD to the design (see thresholds.md).
- Inverse-folding log-likelihood / sequence recovery: score the designed sequence on the designed backbone with ProteinMPNN/SolubleMPNN (and add an ESM-family LM pseudo-log-likelihood if available). Then sample N new sequences for the same backbone and report their median sequence identity to the design and how many refold to the backbone. High recovery and many refolding alternatives indicate a designable, robust backbone.
- Sanity: helix capping residues present, no buried unsatisfied polar side chains in the core, no large internal cavities.
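
The recovery summary can be sketched as follows, assuming each redesign has already been re-predicted and reduced to a (sequence, backbone RMSD) pair. The function name and input layout are hypothetical; the RMSD cut-off is a required argument, to be taken from thresholds.md.

```python
from statistics import median


def recovery_summary(design, redesigns, rmsd_cutoff):
    """redesigns: (sequence, RMSD to the designed backbone in A) pairs.

    Assumes fixed-backbone redesigns, so sequences align position by position.
    """
    if not redesigns:
        raise ValueError("need at least one redesign")
    if any(len(seq) != len(design) for seq, _ in redesigns):
        raise ValueError("redesigns must match the design length")
    identities = [sum(a == b for a, b in zip(design, seq)) / len(design)
                  for seq, _ in redesigns]
    return {
        "n": len(redesigns),
        "median_identity": median(identities),
        "n_refold": sum(rmsd <= rmsd_cutoff for _, rmsd in redesigns),
    }
```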

## 7. Format, termini, manufacturability
- Termini: report the relative SASA of the first/last 3 residues and their minimum distance to any target atom in the complex; recommend the terminus that is exposed and ≥ 15–20 Å from the interface for His/Strep tags, Fc, albumin-binding domains or PEG. If neither qualifies, say so, because it changes how the protein can be made and how its half-life can be extended.
- Host: Cys-free, no required glycosylation, < 15 kDa → E. coli cytoplasmic expression is the default assumption; note anything that argues otherwise.
- A280: count W and Y; if both are zero (common for small helical designs), the protein cannot be quantified by A280, so flag it for the lab.
- Gene synthesis: for a codon-optimised coding sequence, report GC % (aim 40–60 %), longest homopolymer (flag ≥ 8) and direct/inverted repeats ≥ 12 bp; vendors' complexity screens reject sequences on these features.
- Intended format → PK note: state the intended use (bare binder, Fc fusion, albumin-binder fusion, multimer, imaging tracer) and the half-life class it implies (bare < 30–50 kDa: renal filtration, minutes–hours; albumin-binding: days; Fc: days–weeks). Do not claim PK values derived from sequence.
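
A minimal sketch of the three computable items in this list: termini, A280 and gene synthesis. The function names and input layouts are hypothetical. The extinction coefficient uses the usual per-residue values (W 5500, Y 1490 M⁻¹ cm⁻¹) and assumes no disulfides, and repeats are detected as exact 12-mer matches, which is simpler than a vendor's screen.

```python
import math
import re
from collections import defaultdict
from statistics import fmean


def terminus_report(binder_atoms, target_xyz, rel_sasa, n=3):
    """binder_atoms: (1-based position, xyz) pairs from the complex model."""
    length = len(rel_sasa)
    ends = {"N": range(1, n + 1), "C": range(length - n + 1, length + 1)}
    return {
        end: {
            "rel_sasa": fmean(rel_sasa[p - 1] for p in positions),
            "min_dist": min(math.dist(xyz, t) for pos, xyz in binder_atoms
                            if pos in positions for t in target_xyz),
        }
        for end, positions in ends.items()
    }


def epsilon_280(seq):
    """Molar extinction coefficient; assumes no disulfides. 0 means no A280."""
    return 5500 * seq.count("W") + 1490 * seq.count("Y")


def gene_report(dna, k=12):
    """GC %, longest homopolymer and exact k-mer repeats (uppercase ACGT)."""
    index = defaultdict(list)
    for i in range(len(dna) - k + 1):
        index[dna[i:i + k]].append(i)
    complement = str.maketrans("ACGT", "TGCA")
    inverted = set()
    for kmer, starts in index.items():
        partner = index.get(kmer.translate(complement)[::-1], [])
        # Require a downstream, non-overlapping reverse complement.
        if any(j >= starts[0] + k for j in partner):
            inverted.add(kmer)
    return {
        "gc_percent": 100 * sum(b in "GC" for b in dna) / len(dna),
        "homopolymer": max(len(m.group()) for m in re.finditer(r"(.)\1*", dna)),
        "direct": sorted(s for s, starts in index.items() if len(starts) > 1),
        "inverted": sorted(inverted),
    }
```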

## 8. Immunogenicity (computable part only)
If an HLA class II binding predictor such as NetMHCIIpan, IEDB consensus or MixMHC2pred is installed (and licensed where required), scan 15-mers against a reference DRB1 panel and report predicted strong-binder density per 100 residues beside the same number for reference proteins run identically. Otherwise list under "not checked". Never describe a de novo sequence as "human-like"; the computable levers are epitope density and aggregation risk, and the decisive assays are in vitro (MAPPs, donor T-cell assays).
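
A minimal sketch of the bookkeeping around the predictor, which is not called here. It assumes the strong-binder calls have been parsed into (allele, binding core) pairs, and it counts each pair once because overlapping 15-mers often share a core; that de-duplication and the function names are assumptions.

```python
def tile_peptides(seq, length=15):
    """All overlapping peptides to submit to the installed predictor."""
    return [seq[i:i + length] for i in range(len(seq) - length + 1)]


def epitope_density(seq, strong_calls):
    """Unique (allele, core) strong-binder calls per 100 residues.

    Assumption: strong_calls was parsed from the predictor's output upstream.
    """
    return 100 * len(set(strong_calls)) / len(seq)
```

The raw count grows with panel size, so densities are comparable only when the allele panel, predictor and counting rule are the same for the design and the reference proteins.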
