# Dossier template (a markdown dossier plus a per-design CSV)

Write for a reviewer who did not watch you work. Numbers for controls sit beside numbers for designs. Every section ends with what it does NOT establish.

## 0. Summary (5–8 lines)
How many designs pass your pre-stated consensus rule; the controls' scores; how many candidates you set aside and the commonest reason; the two or three developability flags that recur; what was not checked.

## 1. Binding evidence beyond the objective
A table of the predictors used in design/scoring vs the predictors used here. Per design: interface confidence summarised per predictor across seeds, DockQ / iRMSD to the designed pose, and the consensus call. Controls run through the identical protocol, with their numbers: positive(s) (name and provenance, e.g. "chain B of PDB xxxx"), scrambles, an unrelated folded protein, a decoy target. One sentence on independence (which of these models share training data or architecture with your design tools).
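
One way to make the consensus call mechanical, as a minimal sketch: it assumes ipTM as the interface confidence, a mean over seeds for confidence and a worst-seed minimum for DockQ. The function name and input layout are hypothetical, and the thresholds have no defaults because they should come from your pre-stated rule.

```python
from statistics import mean


def consensus_call(runs, min_iptm, min_dockq, min_predictors):
    """Hypothetical helper. `runs` maps predictor -> [(iptm, dockq), ...], one tuple per seed."""
    passing = []
    for predictor, seeds in runs.items():
        # Assumption: confidence is averaged over seeds, pose agreement takes the worst seed.
        iptm_mean = mean(iptm for iptm, _ in seeds)
        dockq_min = min(dockq for _, dockq in seeds)
        if iptm_mean >= min_iptm and dockq_min >= min_dockq:
            passing.append(predictor)
    # Return the agreeing predictors too, so their independence can be judged.
    return len(passing) >= min_predictors, sorted(passing)
```

Call the same function with the same thresholds on designs and controls. For a lower-is-better metric such as iPAE, flip the comparison.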

## 2. Function
Superposition test against the complex with the natural partner or known ligand. Per design: clash volume or clashing-atom count, footprint overlap fraction, and "predicted blocker yes/no".
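
A sketch of the two numbers behind the blocker call, assuming both complexes are already superposed on the target and coordinates are heavy-atom (x, y, z) tuples in Å. The helper names, the plain distance cutoffs (in place of van der Waals radii) and the choice of the partner's footprint as denominator are assumptions.

```python
from math import dist


def clashing_atom_count(binder_xyz, partner_xyz, cutoff):
    """Hypothetical helper: binder atoms closer than `cutoff` to any partner atom."""
    return sum(any(dist(b, p) < cutoff for p in partner_xyz) for b in binder_xyz)


def footprint(target_atoms, ligand_xyz, cutoff):
    """Target residues with any atom within `cutoff` of the ligand.

    `target_atoms` is a list of (residue_id, xyz) pairs (assumed layout).
    """
    return {
        res
        for res, xyz in target_atoms
        if any(dist(xyz, atom) <= cutoff for atom in ligand_xyz)
    }


def overlap_fraction(binder_footprint, partner_footprint):
    """Share of the partner's footprint that the binder also covers (assumed definition)."""
    if not partner_footprint:
        raise ValueError("partner footprint is empty; check the superposition")
    return len(binder_footprint & partner_footprint) / len(partner_footprint)
```

Report both numbers: a binder can clash with the partner while sharing little of its footprint. State the cutoffs beside the values.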

## 3. Specificity and species cross-reactivity
Per design × panel protein: confidence and whether a pose forms at all. Paralog/off-target rows: low confidence is the desired result. Ortholog rows: report as predicted cross-reactivity (wanted or not, per the use case). State that co-folding confidence separates on-target from off-target binding only roughly.
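
A possible per-design roll-up of the panel, assuming a higher-is-better confidence. The row layout, the kind labels and the "margin" column (on-target confidence minus the highest off-target confidence) are hypothetical additions for illustration.

```python
def specificity_row(on_target_conf, panel):
    """Hypothetical helper. `panel` holds (name, kind, confidence, pose_forms) tuples.

    Assumed kinds: "paralog", "off_target", "ortholog".
    """
    unwanted = [row for row in panel if row[1] in ("paralog", "off_target")]
    # The highest-confidence unwanted hit is the one to show the reviewer.
    top = max(unwanted, key=lambda row: row[2], default=None)
    return {
        "top_off_target": top[0] if top else None,
        "margin": on_target_conf - top[2] if top else None,
        "off_target_poses": sorted(name for name, _, _, pose in unwanted if pose),
        # Orthologs are listed, not scored: whether they are wanted depends on the use case.
        "predicted_cross_reactive": sorted(
            name for name, kind, _, pose in panel if kind == "ortholog" and pose
        ),
    }
```

The margin is a descriptive number, not a selectivity estimate, so it carries no threshold here.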

## 4. Robustness
Per design: pose persistence across seeds/models (contact-persistence fraction, pose RMSD spread); self-association co-fold result; monomer refold pLDDT/RMSD. For the leads: proposed binding-dead mutant(s) and their re-predicted scores.
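
A minimal sketch of the two pose-persistence numbers. It assumes contacts are sets of (binder residue, target residue) pairs and that each pose is a list of binder Cα coordinates already aligned on the target; both definitions and the function names are assumptions, so state whichever you use.

```python
from itertools import combinations
from math import dist, sqrt
from statistics import mean


def contact_persistence(design_contacts, seed_contacts):
    """Assumed definition: mean share of designed contacts recovered per seed/model."""
    return mean(
        len(design_contacts & contacts) / len(design_contacts)
        for contacts in seed_contacts
    )


def rmsd(pose_a, pose_b):
    """RMSD with no refitting, so a shifted binder counts as a changed pose."""
    if len(pose_a) != len(pose_b):
        raise ValueError("poses must list the same atoms in the same order")
    return sqrt(mean(dist(a, b) ** 2 for a, b in zip(pose_a, pose_b)))


def pose_rmsd_spread(poses):
    """Mean and maximum pairwise RMSD; needs at least two poses."""
    pairwise = [rmsd(a, b) for a, b in combinations(poses, 2)]
    return mean(pairwise), max(pairwise)
```

Aligning on the target rather than on the binder matters: a binder-aligned RMSD stays low when the same fold docks at a different site.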

## 5. Native context
Target glycosylation sequons/annotated sites, disulfides and natural variants within or adjacent to each footprint; result of re-predicting the leads against the full extracellular region / full domain architecture; binder approach direction relative to the membrane or neighbouring domains.
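
A sketch of the sequon check, covering only the canonical N-linked motif (N-X-S/T, X not P). It assumes contiguous residue numbering and that you supply the footprint and a hypothetical "shell" set of spatially neighbouring residues from the structure; the helper names are illustrative.

```python
import re

# Lookahead consumes only the N, so overlapping sequons are all reported.
SEQUON = re.compile(r"N(?=[^P][ST])")


def sequons(sequence, first_resnum=1):
    """Residue numbers of sequon asparagines (assumes gap-free numbering)."""
    return [m.start() + first_resnum for m in SEQUON.finditer(sequence.upper())]


def classify_sites(sites, footprint, shell):
    """Hypothetical helper: label each site relative to a binder footprint."""
    labels = {}
    for site in sites:
        if site in footprint:
            labels[site] = "within"
        elif site in shell:
            labels[site] = "adjacent"
        else:
            labels[site] = "distant"
    return labels
```

The same classifier takes disulfide cysteines or variant positions. A sequon marks a possible site, not an occupied one, so list annotated sites separately.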

## 6. Developability (per-design table + prose on recurring flags)
Exposed liabilities, each marked as in or out of the interface; pI, net charge and the largest positive and negative charge patches; hydrophobic-patch and SAP-like maxima for interface vs free surface; aggregation-prone windows; protease-exposed sites; stability/designability proxies; free-terminus recommendation; host/A280/gene-synthesis notes; interface His; intended format and its PK implication; epitope density if computed. Compare to reference proteins if you have them; no pass/fail language without a sourced threshold.
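
A few of these columns can be sketched from the sequence plus per-residue exposure. The pKa values below are an assumed generic set (tools differ, and folded-state shifts are ignored); the function names and the relative-SASA cutoff are hypothetical. The A280 coefficients are the usual Trp/Tyr/cystine values in water.

```python
# Assumed model pKa values; swap in the set you cite in the dossier.
PKA_POS = {"K": 10.8, "R": 12.5, "H": 6.5}
PKA_NEG = {"D": 3.9, "E": 4.1, "C": 8.5, "Y": 10.1}
PKA_NTERM, PKA_CTERM = 8.6, 3.6


def net_charge(seq, ph):
    """Henderson-Hasselbalch sum; treats both termini and all Cys as free."""
    basic = [PKA_NTERM] + [PKA_POS[aa] for aa in seq if aa in PKA_POS]
    acidic = [PKA_CTERM] + [PKA_NEG[aa] for aa in seq if aa in PKA_NEG]
    positive = sum(1 / (1 + 10 ** (ph - pka)) for pka in basic)
    negative = sum(1 / (1 + 10 ** (pka - ph)) for pka in acidic)
    return positive - negative


def isoelectric_point(seq, tol=1e-4):
    """Bisection works because net charge falls monotonically with pH."""
    low, high = 0.0, 14.0
    while high - low > tol:
        mid = (low + high) / 2
        if net_charge(seq, mid) > 0:
            low = mid
        else:
            high = mid
    return (low + high) / 2


def extinction_280(seq, n_disulfides=0):
    """Molar extinction coefficient at 280 nm, in M^-1 cm^-1."""
    return 5500 * seq.count("W") + 1490 * seq.count("Y") + 125 * n_disulfides


def exposed_motifs(seq, motif, rel_sasa, interface, cutoff):
    """(1-based position, in_interface) for motifs whose first residue is exposed."""
    return [
        (i + 1, i + 1 in interface)
        for i in range(len(seq))
        if seq.startswith(motif, i) and rel_sasa[i] >= cutoff
    ]
```

A design with no Trp or Tyr gives a near-zero coefficient, which is the case the A280 note should flag.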

## 7. Interface metrics (uncalibrated unless Rosetta/FoldX available)
Buried SASA, shape complementarity, H-bonds/salt bridges, buried unsatisfied polar atoms and interface hydrophobic fraction, with designs and the positive control side by side.
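
Buried SASA and the hydrophobic fraction follow from per-residue SASA computed twice with any SASA tool: once for each chain alone (same coordinates) and once in the complex. A minimal sketch; the key layout and the area-weighted definition of the fraction are assumptions.

```python
# Hydrophobic set from developability-checks.md: A, V, I, L, M, F, W, Y, P (C if present).
HYDROPHOBIC = set("AVILMFWYPC")


def interface_burial(sasa_isolated, sasa_complex):
    """Hypothetical helper. Both dicts map (chain, resnum, one_letter) -> SASA in A^2.

    Returns total buried area over both chains and its hydrophobic share.
    """
    # Clamp at zero: numerical noise can make a residue look slightly more exposed when bound.
    buried = {
        key: max(0.0, area - sasa_complex[key]) for key, area in sasa_isolated.items()
    }
    total = sum(buried.values())
    if total == 0:
        return 0.0, None  # no interface, so the fraction is undefined
    hydrophobic = sum(area for key, area in buried.items() if key[2] in HYDROPHOBIC)
    return total, hydrophobic / total
```

Some tools report half of this total as "interface area", so say which convention the column uses and apply it to the positive control too.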

## 8. Candidates set aside
Table: candidate, the check it failed, the value it scored on that check, what replaced it.
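
If you log rejections as you go, the table and the commonest reason for the summary can come from the same records. A small sketch; the tuple layout, column titles and function names are hypothetical.

```python
from collections import Counter

HEADER = ("candidate", "failed check", "value", "replaced by")  # assumed column titles


def set_aside_table(records):
    """Render (candidate, check, value, replacement) tuples as a markdown table."""
    rows = [HEADER, ("---",) * len(HEADER), *records]
    # Escape pipes so a cell cannot break the table layout.
    return "\n".join(
        "| " + " | ".join(str(cell).replace("|", "\\|") for cell in row) + " |"
        for row in rows
    )


def commonest_reason(records):
    """(check, count) for the most frequent failed check, or None if nothing was set aside."""
    counts = Counter(check for _, check, _, _ in records)
    return counts.most_common(1)[0] if counts else None
```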

## 9. Not checked, and why
Every item from Parts A and B of the skill that you did not run (tool absent, licence, time, no sequence available), and every lab-only property (expression/SEC, affinity/kinetics, specificity panel, Tm, protease/serum stability, structure, immunogenicity assays, PK).

## The per-design CSV
One row per design. The first column is the binder sequence (so rows can be joined to whatever table lists the designs), followed by one column per reported quantity, with a self-explanatory name and units in the header (e.g. af2ig_ipae_mean, boltz_dockq_to_design_min, monomer_plddt, monomer_rmsd_A, consensus_pass, blocker, homodimer_iptm, n_exposed_NG, pI, net_charge_pH7.4, max_pos_patch_A2, max_hphob_patch_free_A2, sap_max_free, free_terminus, a280_measurable, …). Include the controls as extra rows with a 'role' column (design / positive_control / scramble / decoy).
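
A minimal writer for this layout. The column name 'sequence' and the 'NA' fill for quantities not computed are assumptions, as is the function name.

```python
import csv
import io

# The four roles named in the template.
ROLES = {"design", "positive_control", "scramble", "decoy"}


def dossier_csv(rows, metric_columns):
    """Hypothetical helper: dict rows -> CSV text with the binder sequence first."""
    for row in rows:
        if row.get("role") not in ROLES:
            raise ValueError(f"unknown role: {row.get('role')!r}")
    buffer = io.StringIO()
    # restval fills missing metrics; a key outside fieldnames raises ValueError by default,
    # which catches misspelled column names.
    writer = csv.DictWriter(
        buffer, fieldnames=["sequence", "role", *metric_columns], restval="NA"
    )
    writer.writeheader()
    writer.writerows(rows)
    return buffer.getvalue()
```

A decoy-target row can repeat a design's sequence, so filter on role before joining on the first column.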
