# Honest-limits language (use verbatim or close to it)

On binding evidence:
- "Every number in sections 1–5 is a structure predictor's opinion. The predictors used here and in design were trained on the same public structure database, so their agreement is correlated evidence, not independent replication."
- "The controls show the pipeline is not trivially fooled — it separates a known binder from scrambled and decoy sequences — not that these designs bind."
- "Published calibration says confidence filters of this kind raise wet-lab hit rates (roughly an order of magnitude over physics-only filtering) and do not predict affinity or rank binders by strength."
- "A design that is confidently predicted in a pose other than the designed one has failed this check even if its confidence is high."
- If a consensus rule was used to select designs: "Because this rule was used for selection, it is part of the objective for the final set and no longer an independent check."
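
The "correlated evidence" point can be made concrete with a textbook simplification that is not part of this pipeline. Assume $n$ predictors whose errors share a variance $\sigma^2$ and a single pairwise correlation $\rho$ (all three symbols are introduced here for illustration). The variance of their mean score $\bar{x}$, and the number of independent predictors that would give the same variance, are then:

$$
\operatorname{Var}(\bar{x}) = \frac{\sigma^2}{n}\bigl(1 + (n-1)\rho\bigr),
\qquad
n_{\mathrm{eff}} = \frac{n}{1 + (n-1)\rho}
$$

With hypothetical values $n = 3$ and $\rho = 0.8$, $n_{\mathrm{eff}} = 3 / 2.6 \approx 1.15$: three agreeing predictors would carry little more weight than one.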
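
The pose rule above can be sketched as follows, assuming pose agreement is measured as binder RMSD after both complexes have already been superposed on the target. The function names, the 0-to-1 confidence scale, and both thresholds are hypothetical, not values used by this pipeline.

```python
import math

# Hypothetical thresholds, for illustration only.
MIN_CONFIDENCE = 0.8  # assumed 0-to-1 confidence scale
MAX_POSE_RMSD = 2.0   # angstroms


def rmsd(a, b):
    """RMSD between matched coordinate lists; performs no superposition."""
    if not a or len(a) != len(b):
        raise ValueError("need two non-empty lists of equal length")
    return math.sqrt(sum(math.dist(p, q) ** 2 for p, q in zip(a, b)) / len(a))


def pose_check(confidence, designed, predicted):
    """Assumes both binder coordinate lists are in the target's frame."""
    # Pose is tested first, so high confidence cannot rescue a wrong pose.
    if rmsd(designed, predicted) > MAX_POSE_RMSD:
        return "fail: wrong pose"
    if confidence < MIN_CONFIDENCE:
        return "fail: low confidence"
    return "pass"


# Toy coordinates: the same binder shape, displaced 10 angstroms along z.
designed = [(0.0, 0.0, 0.0), (3.8, 0.0, 0.0)]
displaced = [(x, y, z + 10.0) for x, y, z in designed]
print(pose_check(0.95, designed, displaced))  # prints "fail: wrong pose"
```

Superposing on the target rather than on the binder matters here: aligning the binder to itself would remove exactly the displacement the check is meant to detect.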

On developability:
- "There is no validated computational developability gauntlet for de novo miniproteins; antibody flag sets (TAP, clinical-stage assay panels) are calibrated on IgGs and do not transfer. Values are shown against reference proteins for orientation, not as pass/fail."
- "Solubility, expression, aggregation, stability and protease resistance are measured properties; the descriptors here flag risks and cannot clear them."
- "Pharmacokinetics is determined mainly by size and format at this scale, not by sequence; no PK is predicted here beyond the format note."
- "Immunogenicity risk has a computable component (predicted T-cell epitope content, aggregation) and non-computable ones (impurities, route, target biology, pre-existing antibodies); the decisive assessments are in vitro and clinical."
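
One way to show a value "for orientation" without implying a verdict is sketched below, assuming each descriptor has been computed for a small set of reference proteins. The function name, the output wording, and the example numbers are hypothetical.

```python
from statistics import median


def orientation_line(descriptor, value, reference_values):
    """Place a value relative to reference proteins; returns no pass/fail."""
    low, high = min(reference_values), max(reference_values)
    mid = median(reference_values)
    # Position words describe location only; "within" does not clear a risk.
    if value < low:
        position = "below"
    elif value > high:
        position = "above"
    else:
        position = "within"
    return (f"{descriptor}: {value:g} ({position} reference range "
            f"{low:g} to {high:g}, median {mid:g})")


# Hypothetical numbers, not measurements.
print(orientation_line("net charge", -6, [-4, -1, 2]))
# prints "net charge: -6 (below reference range -4 to 2, median -1)"
```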

On scope:
- "Not checked (section 9) lists everything this dossier does not cover; absence from the flag lists above is not evidence of absence."
