# Thresholds and where they come from

Treat these as the literature's conventions, not as laws. Cite the source whenever you apply one. Where no threshold is given, report the raw value and compare it with your controls or reference proteins.

## Complex re-prediction (Part A1, A4)
| Quantity | Convention | Source |
|---|---|---|
| AF2 interface pAE ("pAE_interaction") | < 10 → sharply higher experimental success; used as the pass mark in RFdiffusion's in-silico success definition | Bennett et al., Nat Commun 2023 (PMC10163288): AF2 with target template + initial guess; "sharp increases in success rates for designs with pAE_interaction < 10"; retrospectively AF2 filtering would have raised success nearly 10-fold, and two prospective AF2-filtered libraries had 8- and 30-fold higher success than physics-filtered ones. The < 10 mark is calibrated for AF2 with initial guess; other predictors' PAE values have not been calibrated this way. Watson et al. (RFdiffusion), Nature 2023 (PMC10468394): in-silico success = monomer pLDDT > 80, interaction pAE < 10, monomer RMSD to design < 1 Å |
| ipSAE (interface-restricted pTM from the PAE matrix) | higher is better; across 3,766 lab-tested designs AF3 ipSAE_min gave 1.4× the average precision of ipAE; best combined with physics descriptors; performance varies by target | Dunbrack, bioRxiv 2025 (PMC11844409); Overath et al., bioRxiv 2025 10.1101/2025.08.14.670059 |
| ipTM / i_pTM | binary binder/non-binder predictor; "does not correlate with the interaction affinity"; BindCraft's own AF2 acceptance marks are pLDDT > 0.8 (0–1 scale), i_pTM > 0.5, i_pAE (normalised) < 0.35 (verify against its default_filters.json before quoting) | Pacesa et al. (BindCraft), Nature 2025 (PMC12507698). The Adaptyv EGFR competition organisers' round-2 analysis found no significant correlation between any ranking metric (ipTM, iPAE, ESM2 pseudo-log-likelihood) and measured KD; competition write-up: Cotet et al., bioRxiv 10.1101/2025.04.17.648362 |
| DockQ (pose agreement between two models of the same complex) | ≥ 0.80 high, ≥ 0.49 medium, ≥ 0.23 acceptable, < 0.23 incorrect (cut-offs that map DockQ onto the CAPRI quality classes) | Basu & Wallner, PLoS One 2016 (DockQ); DockQ v2 |
| Binder RMSD, predicted complex vs design | ≈ 1–2 Å is what solved de novo complexes achieve vs their design models | Predictor vs experiment: AF2 with target template + initial guess reproduced 5/5 previously solved minibinder complexes to ≈ 1–2 Å (Bennett 2023). Experiment vs design model: Gainza et al., Nature 2023 (two binder co-crystals, 0.8 and 2.0 Å backbone RMSD to design); Pacesa et al. 2025 (BindCraft BBF-14 complex, 1.7 Å); Cao et al., Nature 2022 (five solved complexes, 0.6–2.5 Å) |

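To show what sits behind the DockQ classes in the table, the sketch below combines the fraction of reference contacts recovered (Fnat), the interface RMSD and the ligand RMSD with the 1.5 Å and 8.5 Å scaling constants from Basu & Wallner 2016. It assumes those three inputs were already computed by a structure tool; the function names are hypothetical.

```python
def dockq(fnat, irms, lrms):
    """Average of Fnat and two scaled RMSD terms (inputs assumed precomputed, RMSDs in Å)."""
    def scaled(rms, d):
        # Equals 1 at zero RMSD and 0.5 when rms == d.
        return 1 / (1 + (rms / d) ** 2)

    return (fnat + scaled(irms, 1.5) + scaled(lrms, 8.5)) / 3


def dockq_class(score):
    """Map a DockQ score onto the quality classes; lower bounds are inclusive."""
    for cutoff, label in ((0.80, "high"), (0.49, "medium"), (0.23, "acceptable")):
        if score >= cutoff:
            return label
    return "incorrect"


score = dockq(fnat=0.5, irms=1.5, lrms=8.5)  # invented inputs
print(score, dockq_class(score))  # 0.5 medium
```
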
## Monomer (Part A2, B6)
| Quantity | Convention | Source |
|---|---|---|
| Monomer pLDDT | > 80 | RFdiffusion in-silico criteria (Watson 2023) |
| Monomer RMSD to design | < 1 Å (RFdiffusion); bound-vs-unbound binder RMSD < 3.5 Å (BindCraft filter) | Watson 2023; Pacesa 2025 |
| Typical de novo miniprotein stability | Tm > 70 °C (many > 90 °C); trypsin-resistant; stable for weeks at room temperature | Chevalier et al., Nature 2017 (PMC5802399); Cao et al., Science 2020 (PMC7857403); Rocklin et al., Science 2017 (> 15,000 designs, protease stability measured by yeast display); Tsuboyama et al., Nature 2023 (776,298 stability measurements, domains of 40–72 aa) |
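
The two RFdiffusion monomer marks are applied together with interaction pAE < 10, and a design has to clear all three. A minimal sketch of that gate, assuming the metrics are already computed and the RMSD was taken after superposition; the class, field and function names are hypothetical. The scale check is there because RFdiffusion quotes pLDDT on 0–100 while BindCraft quotes it on 0–1.

```python
from dataclasses import dataclass


@dataclass(frozen=True)
class DesignMetrics:  # hypothetical container
    monomer_plddt: float    # 0-100 scale
    pae_interaction: float  # AF2 with initial guess
    monomer_rmsd: float     # Å, predicted monomer vs design, after superposition


def in_silico_failures(m):
    """Return the criteria a design misses; an empty list means it passes."""
    if m.monomer_plddt <= 1.0:
        # Assumption: a value this low means a 0-1 scale was passed by mistake.
        raise ValueError("pLDDT looks like a 0-1 value; multiply by 100")
    checks = {
        "pLDDT > 80": m.monomer_plddt > 80,
        "pAE_interaction < 10": m.pae_interaction < 10,
        "RMSD < 1": m.monomer_rmsd < 1,
    }
    return [name for name, ok in checks.items() if not ok]


# Invented values.
print(in_silico_failures(DesignMetrics(91.0, 6.5, 0.7)))   # []
print(in_silico_failures(DesignMetrics(85.0, 12.0, 0.9)))  # ['pAE_interaction < 10']
```

Returning the missed criteria rather than a bare yes/no makes it easy to report which mark a design failed.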

## Interface physics (Part A11): BindCraft's default filters, for orientation
Shape complementarity > 0.60; > 3 interface H-bonds; < 4 unsatisfied buried polar atoms at the interface; binder surface hydrophobicity < 35 %. These values are as reported in the methods of Pacesa et al. 2025; check whether each inequality is strict or inclusive against BindCraft's default_filters.json before quoting them as exact. Rosetta ddG "remains an effective filter" but discriminated worse than AF2 pAE (Bennett 2023).
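
Inclusivity matters most for the integer counts, where landing exactly on the threshold is common. One way to handle that, sketched below, is to label such values "borderline" instead of forcing a pass or fail. The key names are hypothetical and are not BindCraft's field names.

```python
import math
import operator

# Hypothetical keys; thresholds and directions are the values quoted in the text.
INTERFACE_FILTERS = {
    "shape_complementarity": (operator.gt, 0.60),
    "interface_hbonds": (operator.gt, 3),
    "unsatisfied_buried_polar": (operator.lt, 4),
    "surface_hydrophobicity_pct": (operator.lt, 35),
}


def grade_interface(values):
    """Label each metric pass, fail, or borderline (equal to its threshold)."""
    grades = {}
    for name, (compare, threshold) in INTERFACE_FILTERS.items():
        value = values[name]
        if math.isclose(value, threshold):
            grades[name] = "borderline"  # outcome depends on strict vs inclusive
        else:
            grades[name] = "pass" if compare(value, threshold) else "fail"
    return grades


example = {  # invented values
    "shape_complementarity": 0.66,
    "interface_hbonds": 3,
    "unsatisfied_buried_polar": 5,
    "surface_hydrophobicity_pct": 28,
}
print(grade_interface(example))
```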

## What the filters do and do not buy
- Adding AF2-type confidence filtering raised wet-lab success roughly an order of magnitude over physics-only filtering (Bennett 2023; Watson 2023 attributes one of RFdiffusion's two orders of magnitude to it).
- These confidence filters are pass/fail enrichers, not affinity predictors (BindCraft; Adaptyv EGFR).
- Expression of modern de novo minibinders was high in the one large public test: in Adaptyv EGFR round 2, 378/400 designs expressed after designers added an expression proxy, and SolubleMPNN was recommended as a final check (Adaptyv blog posts on the competition).
- We know of no published evidence that molecular dynamics improves hit rate beyond these filters; use it only as a red-flag screen.
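
To make "enricher" concrete, here is a small sketch of the arithmetic on an invented library. It assumes enrichment is measured against the unfiltered pool (the published figures compare against physics-filtered libraries instead); the function name and all counts are hypothetical.

```python
def filter_stats(records, passes):
    """records: (score, is_binder) pairs; passes: predicate applied to the score."""
    kept = [hit for score, hit in records if passes(score)]
    total_hits = sum(hit for _, hit in records)
    if not kept or not total_hits:
        raise ValueError("need at least one passing design and one binder")
    hit_rate = sum(kept) / len(kept)
    base_rate = total_hits / len(records)  # assumption: baseline is the unfiltered pool
    return {
        "hit_rate": hit_rate,
        "fold_enrichment": hit_rate / base_rate,
        "recall": sum(kept) / total_hits,
    }


# Invented library of 1,000 designs scored by interface pAE; 20 are true binders.
library = ([(7.0, True)] * 10 + [(8.0, False)] * 40
           + [(15.0, True)] * 10 + [(22.0, False)] * 940)
stats = filter_stats(library, lambda pae: pae < 10)
print(f"hit rate {stats['hit_rate']:.0%}, "
      f"enrichment {stats['fold_enrichment']:.1f}x, recall {stats['recall']:.0%}")
# hit rate 20%, enrichment 10.0x, recall 50%
```

In this toy case a 10-fold enrichment still leaves four of every five passing designs as non-binders and discards half of the real binders.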

## Developability references (Part B)
- Antibody developability flag sets, for orientation only (they are calibrated on clinical IgGs and do not transfer to other folds): Jain et al., PNAS 2017 114:944 (137 clinical-stage mAbs × 12 biophysical assays; approved mAbs carry the fewest flags); Raybould et al., PNAS 2019 116:4025, Therapeutic Antibody Profiler (242 clinical-stage Fvs; five guidelines: total CDR length, CDR-vicinity surface-hydrophobicity patches, positive-charge patches, negative-charge patches, Fv charge symmetry).
- Spatial aggregation propensity (SAP) and the Developability Index: Chennamsetty et al., PNAS 2009; Lauer et al., J Pharm Sci 2012.
- Structure-based aggregation: Aggrescan3D 2.0 (Kuriata et al., NAR 2019; standalone version, Bioinformatics 2019).
- Sequence-based solubility: CamSol (Sormanni et al., J Mol Biol 2015), Protein-Sol (Hebditch et al., Bioinformatics 2017), NetSolP (Thumuluri et al., Bioinformatics 2022).
- β-aggregation: TANGO (Fernandez-Escamilla et al., Nat Biotechnol 2004); AGGRESCAN (Conchillo-Solé et al., BMC Bioinformatics 2007), where a hot spot is ≥ 5 consecutive residues with windowed propensity above threshold and no proline (window 5 for sequences ≤ 75 residues, 7 for ≤ 175).
- Chemical-liability motif ranking (antibody forced-degradation data): Lu et al., mAbs 2019 (131 antibodies carrying clinical-stage variable regions, forced-degradation at low and high pH); Sydow et al., PLoS One 2014. Asn-Gly is by far the most labile deamidation motif; Asp-Gly the most labile isomerisation motif; rates depend on local flexibility and exposure.
- Immunogenicity risk assessment: Jawa et al., Front Immunol 2020 (consensus that the root cause of anti-drug antibodies is a T-cell-dependent response, whether the driver is aggregates, host-cell proteins, impurities, immune modulation from target engagement, or the sequence of the drug itself). HLA-II predictors: NetMHCIIpan 4.x (DTU; academic licence), IEDB tools.
- PK by size: proteins much smaller than albumin (67 kDa; its glomerular sieving coefficient is ≪ 0.01) are renally filtered, with a practical cut-off of ≈ 30–50 kDa; unmodified small proteins clear in minutes to hours (examples: ecallantide, 7 kDa, t½ 2.0 h; anakinra, 17 kDa, t½ 4–6 h). Size-parameterised two-pore PBPK predicts plasma PK across protein sizes a priori (Li & Shah, J Pharmacokinet Pharmacodyn 2019, PMC6531344). Subcutaneous bioavailability of proteins is variable (often 50–95 %). There is no validated sequence→PK model for non-antibody proteins; half-life is set by format (Fc fusion, albumin binding, PEG/PAS/XTEN).
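
The hot-spot rule and the Asn-Gly / Asp-Gly motifs listed above are both simple sequence scans. A minimal sketch follows. The propensity scale and threshold are made-up placeholders, not AGGRESCAN's published values; truncating the window at the termini is also an assumption, and the function names are hypothetical.

```python
import re
from itertools import groupby
from statistics import fmean


def window_for(length):
    """Window sizes quoted in the text; longer sequences are not covered there."""
    if length <= 75:
        return 5
    if length <= 175:
        return 7
    raise ValueError("look up the window size for sequences over 175 residues")


def hot_spots(seq, propensity, threshold, min_run=5):
    """1-based (start, end) runs above threshold that contain no proline."""
    half = window_for(len(seq)) // 2
    # Assumption: the window is truncated at the termini.
    smoothed = [fmean(propensity[aa] for aa in seq[max(0, i - half):i + half + 1])
                for i in range(len(seq))]
    flags = [s > threshold and aa != "P" for aa, s in zip(seq, smoothed)]
    spots, pos = [], 0
    for is_hot, run in groupby(flags):
        n = len(list(run))
        if is_hot and n >= min_run:
            spots.append((pos + 1, pos + n))
        pos += n
    return spots


def liability_motifs(seq):
    """1-based positions of Asn-Gly and Asp-Gly."""
    kind = {"NG": "deamidation", "DG": "isomerisation"}
    return [(m.start() + 1, kind[m.group()]) for m in re.finditer("NG|DG", seq)]


# Placeholder scale (not AGGRESCAN's): 1 for large hydrophobics, 0 otherwise.
TOY_SCALE = {aa: float(aa in "VILFWYM") for aa in "ACDEFGHIKLMNPQRSTVWY"}
toy_seq = "DNGKEVILFVILKEDGS"  # invented sequence
print(hot_spots(toy_seq, TOY_SCALE, threshold=0.5))  # [(6, 12)]
print(liability_motifs(toy_seq))  # [(2, 'deamidation'), (15, 'isomerisation')]
```

A motif hit only marks a site to inspect in the structure, since the rate depends on local flexibility and exposure.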

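For a feel of what the quoted sizes and half-lives imply, a back-of-envelope sketch assuming single-exponential decay. This is a deliberate simplification, not the two-pore PBPK model, and it ignores absorption and distribution. Treating 30–50 kDa as a grey zone is our reading of the practical cut-off, and the function names are hypothetical.

```python
def renal_flag(mass_kda):
    """Coarse size class; treating 30-50 kDa as a grey zone is an assumption."""
    if mass_kda < 30:
        return "expect renal filtration"
    if mass_kda <= 50:
        return "grey zone"
    return "above practical cut-off"


def fraction_remaining(hours, half_life_h):
    """Single-exponential decay (assumption): the level halves every half-life."""
    return 0.5 ** (hours / half_life_h)


# Masses (kDa) and half-lives (h) as quoted in the text.
for name, kda, t_half in (("ecallantide", 7, 2.0),
                          ("anakinra (low end)", 17, 4.0),
                          ("anakinra (high end)", 17, 6.0)):
    left = fraction_remaining(24, t_half)
    print(f"{name}: {renal_flag(kda)}; {left:.3%} left after 24 h")
```

Under this model a 2 h half-life passes through 12 halvings in a day, leaving 1/4096 of the starting level.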